6 min read

Driving Claude Cowork adoption at scale

Deploying the technology is the easy part; getting an organization to actually use it is much harder.

Month-by-month rollout phases for scaling Claude Cowork adoption

| Phase | Timeline | Target level | Actions | What you'd expect to see |
|---|---|---|---|---|
| Evaluate | Month 1 | Champions reach Level 1 | Security review. Identify 2-3 champion teams. Install pre-built plugins. Connect 1-2 core systems. | Champions reporting back use cases. First "this saved me an hour" moments. |
| Pilot | Months 2-3 | Champions reach Levels 2-3 | Champions run real workflows. Weekly check-ins. Measure against defined criteria. Demo wins to adjacent teams. | Measurable time savings. Champions building and scheduling custom skills. Pull from other teams. |
| Scale | Months 4-6 | Department reaches Level 4 | Admin-provisioned plugin marketplace. Encode pilot learnings as org-wide skills. Onboard next wave. | Skills shared across teams. New hires ramping on encoded workflows. Declining support tickets for "how do I." |

In this section, we share a month-by-month framework, mapped to our adoption levels, for scaling Claude Cowork across your organization. Month 1 gets your champions to Level 1 as they become familiar with the tool. Months 2 and 3 get those champions to Levels 2 and 3, where they build and schedule their own skills. Months 4 through 6 take what the champions built and provision it as Level 4 department plugins for everyone else. Each phase has its own audience, rollout approach, and success signal.
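
If you track the rollout yourself, the framework reduces to a small lookup plus a gate. Here is a minimal sketch: the phase names, months, audiences, and levels come from the framework, while the names Phase, phase_for, and ready_to_advance are hypothetical, and treating Level 2 as the minimum bar for leaving the pilot is an assumption.

```python
from dataclasses import dataclass


@dataclass(frozen=True)
class Phase:
    """Hypothetical record for one rollout phase."""
    name: str
    first_month: int
    last_month: int
    audience: str
    min_level: int  # lowest adoption level the audience should reach


PHASES = (
    Phase("Evaluate", 1, 1, "champions", 1),
    # Assumption: the pilot targets Levels 2-3, so 2 is used as the minimum.
    Phase("Pilot", 2, 3, "champions", 2),
    Phase("Scale", 4, 6, "department", 4),
)


def phase_for(month: int) -> Phase:
    """Return the phase whose timeline contains the given month."""
    for phase in PHASES:
        if phase.first_month <= month <= phase.last_month:
            return phase
    raise ValueError(f"month {month} is outside the six-month rollout")


def ready_to_advance(month: int, observed_level: int) -> bool:
    """True if the audience has reached the current phase's minimum level."""
    return observed_level >= phase_for(month).min_level


print(phase_for(3).name)       # Pilot
print(ready_to_advance(3, 1))  # False
```

Gating on the observed level rather than the calendar keeps a team from moving to Scale in month 4 when its champions haven't written any skills yet.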

Month 1: Evaluate

Find your Claude Cowork power users: the early adopters already experimenting with the tool in their day-to-day work. They're your first pilot leads, and most already use AI for chat. Rather than prescribing use cases from above, let them surface the ones that matter to their function.

Have champions start with pre-configured plugins so they get value in their first session. The cold-start problem is real: if someone opens Claude Cowork and doesn't know what to do, they close it. If they open it, type /morning-briefing, and get something useful in ninety seconds, they come back tomorrow. Check out our open-source plugin library, which covers sales, legal, finance, marketing, product, HR, and more.

Connect systems and data sources early. Our pre-built plugins deliver far more when they work from real data and organizational context: a sales plugin that reads your most critical Salesforce dashboard is categorically more useful than one that can't. Connected systems are also what make Level 1 possible; without them, users stay stuck at Level 0 chat.

Months 2-3: Pilot

At this stage, encourage your champions to demo Claude Cowork live for their teams. When your legal team watches a four-hour contract review finish in forty-five minutes on a real contract they recognize, they become champions, too.

Run the pilot with your two or three champion teams against clear evaluation criteria. Check in weekly, not to micromanage, but because pilot teams surface edge cases fast, and you want to hear about them while they're fresh so you can address them before a broader rollout.
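
Clear criteria are easiest to hold to when they're written down as a check. This minimal sketch scores time saved per task and blocks rollout while edge cases remain open. The four-hour to forty-five-minute contract review is the only figure taken from this section; the names TaskRun, time_saved, and ready_for_rollout are hypothetical, and the 25% threshold is an assumption you'd replace with your own.

```python
from dataclasses import dataclass
from statistics import median


@dataclass(frozen=True)
class TaskRun:
    """Hypothetical record of one real workflow run during the pilot."""
    team: str
    baseline_minutes: float  # time the task took by hand
    cowork_minutes: float    # time the task took with Claude Cowork


def time_saved(run: TaskRun) -> float:
    """Fraction of the baseline time that was saved."""
    return 1 - run.cowork_minutes / run.baseline_minutes


def ready_for_rollout(runs, open_edge_cases, min_saving=0.25):
    """Pass only if median savings clear the bar and no edge cases are open.

    Assumption: min_saving=0.25 is a placeholder threshold.
    """
    if not runs or open_edge_cases > 0:
        return False
    return median(time_saved(run) for run in runs) >= min_saving


contract_review = TaskRun("legal", baseline_minutes=240, cowork_minutes=45)
print(f"{time_saved(contract_review):.0%}")     # 81%
print(ready_for_rollout([contract_review], 1))  # False
```

Using the median keeps one spectacular demo from masking a pilot where most tasks barely moved.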

The signal that a pilot is working isn't just hours saved. It's champions starting to write their own skills. When a rep takes the call-prep workflow she's been running by hand and turns it into a /call-prep skill, she's crossed from Level 1 to Level 2, and that skill is now an asset the rest of the org can inherit. When she schedules it to run before every calendar event tagged "external," she's at Level 3. Track how many champion-authored skills exist at the end of the pilot; it's the leading indicator for the scale phase.
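
That indicator can be computed from a simple skill inventory. Here is a minimal sketch, assuming you keep your own list of skills with an author and a scheduled flag (it does not call a Claude Cowork API) and that every champion already reached Level 1 in month 1. The names Skill, champion_level, and champion_authored and the sample authors are hypothetical.

```python
from dataclasses import dataclass


@dataclass(frozen=True)
class Skill:
    """Hypothetical entry in a hand-maintained skill inventory."""
    name: str
    author: str
    scheduled: bool = False  # True if it runs on a trigger, not by hand


def champion_level(champion, skills):
    """Level 3 with a scheduled skill, Level 2 with any skill, else Level 1."""
    own = [skill for skill in skills if skill.author == champion]
    if any(skill.scheduled for skill in own):
        return 3
    # Assumption: champions start the pilot at Level 1.
    return 2 if own else 1


def champion_authored(champions, skills):
    """The leading indicator: how many skills champions wrote themselves."""
    return sum(skill.author in champions for skill in skills)


# Illustrative sample data only.
champions = {"rep_a", "rep_b"}
skills = [
    Skill("/call-prep", author="rep_a", scheduled=True),
    Skill("/morning-briefing", author="pre-built"),
]
print(champion_authored(champions, skills))  # 1
print(champion_level("rep_a", skills))       # 3
print(champion_level("rep_b", skills))       # 1
```

Pre-built skills are excluded from the count on purpose: installing a plugin shows interest, while writing a skill shows a workflow has been encoded.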

Months 4-6: Scale

This is where the economics shift. Every skill built during the pilot is an asset. Your best rep's call prep is now everyone's call prep, and the skill legal built to review marketing blog posts is a template comms can adapt for its own use case. Tribal knowledge gets encoded, reused, and over time shared across teams, rather than walking out the door when someone leaves.

The pattern is bottom-up discovery, top-down scale. Let teams experiment and find what works for their function, then take what works and provision it org-wide through admin-managed plugin marketplaces. The finance plugin that one team built becomes the finance plugin the whole finance org runs, with version control and the ability to push improvements to everyone at once. That's Level 4: a curated, maintained bundle of skills, subagents, and connectors that defines how a department works with Claude.

Level 4 also changes the onboarding equation. A new hire who installs the department's plugin on day one starts at Level 2, not Level 0. They get the encoded workflows before they've had time to develop bad habits, and the floor for the whole team rises.

Zapier: Skills that travel between projects

Zapier's product marketing team uses Claude Cowork to prototype new homepage messaging before involving design or engineering. The workflow is deliberately light: give Claude the existing homepage as a baseline, load a custom skill that encodes the team's voice, positioning intent, and page-structure conventions, then point Claude at the new direction and ask for a revised concept.

Claude navigates to the live page, identifies the core modules, and generates an HTML mockup aligned to the new positioning, with enough fidelity to evaluate copy direction and page structure before anyone opens Figma. The operator stays in a review loop, giving directional edits and working on other things in parallel while Claude Cowork regenerates.
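
The shape of that review loop can be sketched in a few lines. This is an illustration, not Zapier's setup: generate stands in for Claude Cowork producing a mockup, review stands in for the operator, and all function names, the sample inputs, and the five-round cap are assumptions.

```python
def concept_loop(baseline_html, skill, positioning, generate, review,
                 max_rounds=5):
    """Regenerate a mockup until the reviewer has no more edits.

    Assumptions: review(mockup) returns a directional edit, or None to
    approve; max_rounds=5 is a placeholder cap.
    """
    edits = []
    mockup = generate(baseline_html, skill, positioning, edits)
    for _ in range(max_rounds):
        feedback = review(mockup)
        if feedback is None:
            break
        # Keep all edits so earlier direction carries into later rounds.
        edits.append(feedback)
        mockup = generate(baseline_html, skill, positioning, edits)
    return mockup


def fake_generate(baseline_html, skill, positioning, edits):
    """Hypothetical stand-in for the model; ignores baseline and skill."""
    return f"<h1>{positioning}</h1><!-- {len(edits)} edit(s) -->"


# Scripted reviewer: one directional edit, then approval.
responses = iter(["Shorter headline", None])
result = concept_loop("<html></html>", "voice and structure guidelines",
                      "New positioning", fake_generate,
                      lambda mockup: next(responses))
print(result)  # <h1>New positioning</h1><!-- 1 edit(s) -->
```

The baseline and the skill stay fixed across rounds; only the operator's edits accumulate.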

What makes this repeatable is the skill. The team's product marketing (PMM) context travels with the tool, so the next concepting task starts from the same strategic foundation rather than a blank prompt, and anyone on the team can pick it up. It's a Level 2 asset doing Level 4 work: one well-built skill that quietly became how an entire function approaches a recurring problem.

“I connected Claude Cowork to our homepage, a custom skill with our PMM guidelines, and our internal tools through MCP so it could pull from Slack threads, Glean searches, whatever context it needed. Now I give Claude new positioning and ask it to develop versions of our homepage with improved messaging. It looks at the page, works through its steps, and generates an HTML mockup. After 15 minutes I'm sharing it with our team to build on.”
Joe Stych, Head of Product Marketing, Zapier