Foreword: The evolution of AI at work

You lead a team that doesn't write code. The work is contracts, decks, financial models, pipeline reviews, regulatory filings, executive reports. AI has been on every board agenda for two years, and while the engineers at your company are power users, most of your organization still uses it like a chatbot: ask a question, get an answer, go do the work yourself.

The employees seeing real results are the ones who embed AI into how work actually gets done. That means using AI that reads the same spreadsheets your analysts read, drafts against the same templates your legal team uses, and updates the same CRM your reps live in, then hands back finished work rather than suggestions.

The trajectory has been fast. In 2024, using AI at work meant typing into a chat window. In 2025, Claude Code put an agent at the command line, and developers started delegating hours of work at a time. In 2026, Claude Cowork brings that same capability to the desktop for everyone else at your company: analysts, lawyers, account executives, product managers, marketers, and more. And with plugins, skills, and commands, Claude becomes even more customizable and capable.

The evolution of AI at work: from Claude in 2023 to Claude Code in 2025 to Claude Cowork in 2026

| Year | Product       | What it enables                                                                        |
|------|---------------|----------------------------------------------------------------------------------------|
| 2023 | Claude        | Collaborate with Claude. Ask questions, get answers.                                   |
| 2025 | Claude Code   | Build with Claude. Accelerate development cycles and ship faster.                      |
| 2026 | Claude Cowork | Delegate to Claude. Connects to your desktop and files for end-to-end task completion. |

This guide walks through how to deploy Claude Cowork across a business function: where to start, how to structure a pilot, and how to scale what works. The examples come from Anthropic's own finance, legal, sales, and product teams, and from customers running Claude Cowork in production, including Thomson Reuters, Zapier, and Jamf.

While the use cases are specific to Anthropic and the other enterprises featured, the best practices and patterns are not. We hope you find these lessons applicable to your own workflows.