5 min read

Getting started with Claude Cowork

Every function has work that is high-volume, information-dense, and process-driven, and that's exactly the kind of work that office agents like Claude Cowork are good at. We suggest teams start with a pilot, evaluate the results, and scale from there.

In terms of levels, the goal of this phase is modest: get a handful of people from Level 0 (asking Claude questions) to Level 1 (handing Claude a real folder of work and getting a finished deliverable back). You're not building skills or plugins yet; you're finding the two or three workflows where a Level 1 win is obvious enough that the people who experience it will want to encode it.

Choosing your first use case

Good pilot candidates fall into one or more of these categories:

  • High volume, high repetition. Work that happens dozens of times a week and follows a knowable pattern, like meeting prep docs or data pulls.
  • Information-dense synthesis. Work where a person spends their time acting as the integration layer between systems, including pipeline reviews, regulatory monitoring, and quarterly financial reports.
  • Bottleneck-creating work. Speeding up cross-functional work (e.g., legal reviews of marketing blogs or creative briefs) doesn't just save one person time; it unblocks everyone downstream.
  • Expertise-dependent but process-driven. Business reviews, specialized recruiting screens, and product briefs fit the bill: work only your best people do well today, because they've internalized a process nobody wrote down. This category pays back the most: encode that process in a skill and everyone on the team inherits it.

If you don't know where to start, ask Claude. Point Claude Cowork at your department's recent intake, whether that's tickets, requests, email, or whatever system holds the queue, and ask it to categorize the work and tell you where the time goes. This is itself a Level 1 task, and a useful one: Anthropic's Legal team did exactly this with 742 Jira tickets, and the analysis reshaped how they structure intake. (A later section covers this use case in more detail.)
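
To picture the output you're asking for, here is a minimal sketch of an intake analysis: label each ticket, then rank the categories by hours spent. The categories, keywords, tickets, and hours are all made up for illustration, and simple keyword matching stands in for the judgment Claude would apply when reading each ticket.

```python
import re
from collections import Counter

# Hypothetical categories and keywords; the first matching rule wins.
RULES = [
    ("NDA review", {"nda"}),
    ("Marketing review", {"blog", "campaign"}),
    ("Vendor contract", {"vendor", "msa"}),
]


def categorize(title):
    """Return the first category whose keywords appear as whole words."""
    words = set(re.findall(r"[a-z]+", title.lower()))
    for category, keywords in RULES:
        if words & keywords:
            return category
    return "Other"


def where_time_goes(tickets):
    """Return (category, ticket count, hours, share of hours), largest first."""
    counts, hours = Counter(), Counter()
    for title, spent in tickets:
        category = categorize(title)
        counts[category] += 1
        hours[category] += spent
    total = sum(hours.values()) or 1  # avoid dividing by zero
    return [(c, counts[c], h, h / total) for c, h in hours.most_common()]


# Made-up tickets as (title, hours spent) pairs.
tickets = [
    ("NDA for new partner", 2.0),
    ("Mutual NDA redline", 3.0),
    ("Review launch blog", 1.0),
    ("Vendor MSA renewal", 4.0),
]

for category, count, spent, share in where_time_goes(tickets):
    print(f"{category}: {count} ticket(s), {spent:.1f} h, {share:.0%}")
```

Ranking by hours rather than by ticket count matters: a low-volume category can still consume a large share of the team's time, and that may make it the better pilot.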

Structure your evaluation

Before you pilot, run the security review. Claude Cowork reads local files and connects to enterprise systems; your security team will want to understand the data boundaries, the connector permission model, and the auditability options. OpenTelemetry support lets admins export usage and tool activity to Datadog, Splunk, or whatever backend you run. Get this done before users are waiting on it.
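
One common way to route that telemetry is through an OpenTelemetry Collector that receives the data once and forwards it to your backends. The sketch below generates such a Collector configuration. It receives the export's logs over OTLP, and it needs the contrib distribution of the Collector, which includes the Datadog and Splunk HEC exporters. The environment variable names are hypothetical, and your admin documentation is the authority on what Claude Cowork actually sends.

```python
import json

# Exporter settings per backend. The environment variable names are
# hypothetical; the Collector expands ${env:...} when it loads the config.
EXPORTERS = {
    "datadog": {"api": {"key": "${env:DD_API_KEY}"}},
    "splunk_hec": {
        "token": "${env:SPLUNK_HEC_TOKEN}",
        "endpoint": "${env:SPLUNK_HEC_ENDPOINT}",
    },
}


def collector_config(backends):
    """Build a Collector config that forwards OTLP data to each backend."""
    return {
        # Listen on the standard OTLP ports (4317 gRPC, 4318 HTTP).
        "receivers": {
            "otlp": {
                "protocols": {
                    "grpc": {"endpoint": "0.0.0.0:4317"},
                    "http": {"endpoint": "0.0.0.0:4318"},
                }
            }
        },
        "processors": {"batch": {}},
        "exporters": {name: EXPORTERS[name] for name in backends},
        "service": {
            # Forward the export's logs to each backend.
            "pipelines": {
                "logs": {
                    "receivers": ["otlp"],
                    "processors": ["batch"],
                    "exporters": list(backends),
                }
            }
        },
    }


# JSON is also valid YAML, so this output can be saved as the config file.
print(json.dumps(collector_config(["datadog", "splunk_hec"]), indent=2))
```

The receiver in this sketch has no TLS or authentication, so expect your security team to ask for both before it carries real activity data.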

Pilot with two or three champion teams rather than one. A single team gives you one data point, but a handful gives you enough to separate the pattern from the team. Pick teams with a motivated lead who's already experimenting with AI. They'll surface the real use cases faster than a top-down mandate will.

Before you start, agree with the relevant stakeholders on how you'll define success. "Hours saved per week" is measurable. "Transformation" is not.
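
As a rough sketch of how that metric might be calculated, assume each team records minutes per task before the pilot, minutes per task during it, and weekly volume. The team names and figures below are placeholders, not results.

```python
def hours_saved_per_week(baseline_min, pilot_min, tasks_per_week):
    """Minutes saved per task, times weekly volume, converted to hours."""
    return (baseline_min - pilot_min) * tasks_per_week / 60


# Made-up figures: (baseline minutes, pilot minutes, tasks per week).
# Assumption: pilot minutes include time spent checking Claude's output.
teams = {
    "Legal": (45, 20, 24),
    "Sales": (30, 12, 50),
    "Finance": (240, 180, 2),
}

savings = {team: hours_saved_per_week(*figures) for team, figures in teams.items()}

for team, hours in savings.items():
    print(f"{team}: {hours:.1f} hours saved per week")
```

The baseline has to be captured before the pilot begins, and reporting each team separately shows whether a gain holds across teams or belongs to just one.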

Provision plugins at the admin level. When individuals adopt AI tools without oversight you get shadow AI: dozens of private workflows nobody can see, audit, or improve. Admin-provisioned plugins mean consistency across teams, security controls from the first user, and a single place to push updates when you improve a workflow.

Starting points by function

Each of these is a Level 1 entry point: a single, real deliverable Claude produces against your actual files and systems. They're chosen because they convert quickly into Level 2 skills once a team has run them a few times by hand.

First Claude Cowork use cases and success measures by function

| Function  | First use case                                            | What you'd measure                                    |
|-----------|-----------------------------------------------------------|-------------------------------------------------------|
| Legal     | NDA review and redline against your playbook              | Review turnaround time; queue depth                   |
| Finance   | Variance analysis with root-cause commentary              | Time from close to narrative; analyst hours per cycle |
| Sales     | Pre-call research and brief generation                    | Prep time per call; rep-reported confidence           |
| Product   | PRD drafting from customer feedback and analytics         | Time to first reviewable draft                        |
| HR        | Performance review drafting from rubric and manager notes | Cycle completion rate; manager time per review        |
| Marketing | Campaign brief to asset draft against brand guidelines    | Concept-to-review time; rounds of revision            |

Jamf: A custom app in 45 minutes, without the engineers

Jamf's performance review process lives in a spreadsheet most organizations would recognize: seven competency facets, branching logic by level and role, and a structure that makes perfect sense to the HR team and almost nobody else. The usual path to making something like that usable is a full quarter of engineering time and a custom internal app.

Jamf built it as a Claude Cowork skill instead. The skill turns the spreadsheet into a guided, interactive experience: it asks the manager the right questions, applies the right rubric for the role, and produces the review.
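
To make the branching concrete, here is a minimal sketch of that ask, apply, produce sequence. It is not Jamf's skill or rubric: the facets, roles, levels, questions, and function names are hypothetical, it uses two facets instead of seven, and it assumes the most specific matching row wins for each facet.

```python
# Hypothetical rubric rows: (role, level, facet, question).
# "*" matches any role or level.
ROWS = [
    ("*", "*", "Collaboration", "How did they work with other teams?"),
    ("*", "*", "Execution", "What did they deliver against their goals?"),
    ("*", "senior", "Collaboration", "How did they help others grow?"),
    ("engineer", "senior", "Execution", "Which systems did they own end to end?"),
]


def questions_for(role, level):
    """Pick one question per facet, preferring the most specific match."""
    chosen = {}
    for row_role, row_level, facet, question in ROWS:
        if row_role in ("*", role) and row_level in ("*", level):
            # Count how many fields matched exactly rather than by wildcard.
            specificity = (row_role != "*") + (row_level != "*")
            if facet not in chosen or specificity > chosen[facet][0]:
                chosen[facet] = (specificity, question)
    return {facet: question for facet, (_, question) in chosen.items()}


def draft_review(role, level, ask):
    """Ask the manager each question and assemble the answers by facet."""
    questions = questions_for(role, level)
    return "\n".join(f"{facet}: {ask(q)}" for facet, q in questions.items())


# A placeholder stands in for the manager; pass input for a live prompt.
print(draft_review("engineer", "senior", ask=lambda q: f"[answer to: {q}]"))
```

Keeping the rubric as rows mirrors the spreadsheet, so the people who own the process can change a question without touching the logic.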

It's also a clean illustration of the Level 1 to Level 2 jump. The HR team had run the review process by hand against the spreadsheet enough times to know exactly what "good" looked like. Encoding it as a skill took 45 minutes because the workflow was already proven; the skill just made it repeatable.

“We built a skill that turns a complex performance review spreadsheet, seven competency facets, branching logic by level and role, into a guided, interactive experience in Claude Cowork. What would have required a team of engineers building a custom React app, Claude Cowork delivered in 45 minutes. And it's more adaptive than anything we would have built.”
Matt Benyo, Director of AI Initiatives, Jamf