9 min read

How teams at Anthropic use Claude Cowork

Four teams at Anthropic, four archetypes of knowledge work: data-heavy (finance), document-heavy (legal), relationship-heavy (sales), cross-functional (product). Each followed the same pattern: start with a specific pain point, build a plugin, iterate. Read another way, each climbed the same five levels, just against different work. Here's how employees at Anthropic use Claude Cowork, with patterns and best practices you can apply in your own organization.

Finance and strategy

The problem

Financial analysis at Anthropic required deep knowledge of data warehouse schemas, complex SQL, and front-end engineering cycles the team didn't have. Dashboard builds took weeks. Alerts surfaced raw metrics with no context: "revenue down 3%" instead of "revenue down 3% driven by a dip in APAC enterprise renewals." The institutional knowledge of which tables to query and how to interpret them lived in two or three people's heads.

The approach

The team's first step was connecting Claude Cowork to the data warehouse via MCP and asking ad-hoc questions against live data. The next jump was encoding the four queries they kept re-running as skills: an insight agent for ad-hoc questions, a financial statements skill that produces standard reports, a variance analysis skill that explains deltas rather than only flagging them, and a dashboard builder that generates interactive HTML dashboards from a description of what you want to see.

The true unlock, however, came when they shipped a company-wide data skill anyone at Anthropic can install. It knows the schema, the naming conventions, and the quirks of the tables so that a PM or a sales manager can ask a question of the warehouse without knowing SQL or which of seventeen tables has the number they need.
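
To make that concrete, here is a minimal sketch of the kind of knowledge a data skill might capture: which table holds a metric and which quirks to correct for. The table name, columns, quirks, rows, and the build_query helper are all hypothetical, and SQLite stands in for a real warehouse. This is not Anthropic's schema or skill.

```python
import sqlite3

# Hypothetical catalog: where each metric lives and which quirks apply.
METRICS = {
    "revenue": {
        "table": "fct_invoices",
        "expr": "SUM(amount_cents) / 100.0",  # assumed quirk: stored in cents
        "where": "is_test = 0",  # assumed quirk: exclude test accounts
    },
}
DIMENSIONS = {"region", "segment"}  # hypothetical allowed breakdowns


def build_query(metric, by):
    """Hypothetical helper: turn 'metric by dimension' into SQL."""
    if metric not in METRICS or by not in DIMENSIONS:
        raise ValueError(f"unknown metric or dimension: {metric}, {by}")
    m = METRICS[metric]
    return (
        f"SELECT {by}, {m['expr']} FROM {m['table']} "
        f"WHERE {m['where']} GROUP BY {by} ORDER BY {by}"
    )


# In-memory stand-in for the warehouse, filled with made-up rows.
conn = sqlite3.connect(":memory:")
conn.execute(
    "CREATE TABLE fct_invoices "
    "(region TEXT, segment TEXT, amount_cents INTEGER, is_test INTEGER)"
)
conn.executemany(
    "INSERT INTO fct_invoices VALUES (?, ?, ?, ?)",
    [
        ("APAC", "enterprise", 50000, 0),
        ("APAC", "smb", 20000, 0),
        ("EMEA", "enterprise", 30000, 0),
        ("EMEA", "smb", 99900, 1),  # test account, filtered out
    ],
)

rows = conn.execute(build_query("revenue", "region")).fetchall()
print(rows)  # [('APAC', 700.0), ('EMEA', 300.0)]
```

The person asking only names a metric and a breakdown. The table choice and its quirks are written down once instead of living in someone's head.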

The impact

Development time dropped from weeks to hours. Non-technical team members build interactive dashboards without filing a ticket. One account executive built a book-of-business dashboard (credit usage, per-account ARR, momentum indicators, drill-downs) that he uses multiple times a day. His manager now uses it to look across every rep on her team.

Alerts got useful, too. When a metric moves, Claude pulls the context and surfaces the likely driver alongside the number. The conversation moves from "what happened?" to "what do we do about it?"
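
One simple way to pair a number with its likely driver is to break the change down by segment and name the segment that moved furthest in the same direction as the total. The sketch below assumes that approach. The explain_variance function, segment names, and figures are hypothetical, not the team's actual skill or data.

```python
def explain_variance(metric, previous, current):
    """Hypothetical helper: report the total change and its largest contributor.

    Assumes the metric is additive across segments and the prior total is nonzero.
    """
    segments = sorted(previous.keys() | current.keys())
    deltas = {s: current.get(s, 0) - previous.get(s, 0) for s in segments}
    total = sum(deltas.values())
    if total == 0:
        return f"{metric} flat"

    # Pick the segment that moved furthest in the direction of the total.
    pick = min if total < 0 else max
    driver = pick(segments, key=deltas.get)
    direction = "down" if total < 0 else "up"
    pct = abs(total) / sum(previous.values())
    return f"{metric} {direction} {pct:.0%}, driven by {driver} ({deltas[driver]:+})"


# Made-up figures for illustration only.
last_period = {"APAC enterprise renewals": 300, "EMEA": 400, "Americas": 300}
this_period = {"APAC enterprise renewals": 260, "EMEA": 405, "Americas": 305}

alert = explain_variance("revenue", last_period, this_period)
print(alert)  # revenue down 3%, driven by APAC enterprise renewals (-40)
```

The largest contributor shows where to look first. It does not prove the cause.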

Legal

The problem

Legal is information-dense, high-stakes, and chronically bottlenecked. Throughput work, including regulatory monitoring across jurisdictions, internal comms, and ticket triage, consumed hours better spent on judgment calls and complex legal questions. Before Claude, the team's institutional knowledge lived in memos, risk frameworks, and a policy wiki most people hadn't read in full.

The approach

The team built the Legal plugin in an afternoon, not by coding anything, but by pointing Claude at their actual work product: the memos, the risk frameworks, the policy docs. The plugin is a set of markdown files that tell Claude how Anthropic's legal team thinks about risk, reviews launches, and structures advice.

As Pike describes it, the project is recursive: he used Claude to build the plugin, and now uses the plugin every day to do his actual job. The plugin is open-source on GitHub alongside the other knowledge-work plugins, because there's nothing proprietary about it. It's system instructions, not case law.

Legal is the clearest example in the company of skipping rungs of the Claude Cowork adoption ladder. Because the team's process was already written down in memos and frameworks, Pike could go from "here's our policy folder, draft this launch review" to a department plugin in a single afternoon.

The impact

The Anthropic legal team saw immediate returns after adopting Claude Cowork. Regulatory monitoring across dozens of jurisdictions went from reading everything and hoping to catch what matters to reading what Claude flagged and deciding what to do. The team reads what's material instead of triaging the full feed.

Biweekly legal updates for the executive team used to take the better part of a day to compile. Now they take a fraction of that, because Claude does the synthesis across intake tickets, Slack threads, and matter status before anyone opens a doc.

And the team pointed Claude at 742 Jira tickets, the full legal intake backlog, and asked what the work actually looked like. The analysis reshaped how the team structures intake: which categories can be templated, which need a human from the start, and where the queue was backing up and why.
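
A rough sketch of that kind of backlog analysis, assuming each exported ticket carries a category, an age in days, and a flag for whether a standard answer covers it. Those fields, the 80% threshold, the profile_backlog helper, and the sample tickets are hypothetical, not the team's actual data or method.

```python
from collections import defaultdict
from statistics import median


def profile_backlog(tickets, template_share=0.8):
    """Hypothetical helper: summarize intake by category, slowest first."""
    groups = defaultdict(list)
    for ticket in tickets:
        groups[ticket["category"]].append(ticket)

    report = []
    for category, items in groups.items():
        # Share of tickets a standard answer would cover (assumed field).
        share = sum(t["standard_answer"] for t in items) / len(items)
        report.append({
            "category": category,
            "count": len(items),
            "median_days": median(t["days_open"] for t in items),
            "route": "template" if share >= template_share else "human first",
        })
    # The longest median age points to where the queue backs up.
    return sorted(report, key=lambda row: row["median_days"], reverse=True)


# Made-up tickets for illustration only.
tickets = [
    {"category": "nda", "days_open": 1, "standard_answer": True},
    {"category": "nda", "days_open": 2, "standard_answer": True},
    {"category": "nda", "days_open": 1, "standard_answer": True},
    {"category": "launch review", "days_open": 12, "standard_answer": False},
    {"category": "launch review", "days_open": 20, "standard_answer": False},
    {"category": "launch review", "days_open": 9, "standard_answer": True},
]

report = profile_backlog(tickets)
for row in report:
    print(row)
```

Counts and ages show where the queue is slow. Explaining why still takes reading the tickets themselves.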

The plugin is generic out of the box and gets good when customized. The version Anthropic Legal runs internally has the team's playbooks, risk frameworks, and what they call the Legal Constitution baked in.

Sales

The problem

Reps spent more time documenting work than doing it. The context for any given account lived in Salesforce, email, Gong recordings, Slack, and somebody's memory, and before every call, someone had to reassemble it. That meant thirty minutes of prep for a call that might yield fifteen minutes of useful conversation, multiplied across a book of hundreds of accounts.

The approach

The sales plugin encodes how the team's best sellers work as five skills: a morning briefing that organizes the day, call prep that pulls the full account context into one brief, post-call follow-up that drafts the email and updates the opportunity, competitive intelligence that tracks what's moving in the market, and asset creation that generates custom collateral on demand.

These Claude Cowork-powered systems surface information to the rep rather than requiring the rep to go find it.

The impact

The morning briefing organizes the day in about two minutes: today's calls, which deals need attention, what changed overnight. Call prep that took thirty minutes of manual research happens in the background while you're on the previous call.

One rep built a skill that auto-updates Salesforce opportunities after calls: Claude takes the call context, fills in every required field, and writes the description, use cases, notes, and next steps, formatted the way he wants them. He started with a validation step on every update. After enough manual checks confirmed Claude was getting it right, he removed the validation and now lets it run. That progression (run it supervised, then run it scheduled) is the Level 2 to Level 3 move, and it saves hours per week.
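
The rep made that call by hand, but the same idea can be sketched as a gate that requires review until enough drafts in a row pass unchanged. The ReviewGate class, the streak rule, and the review and write callbacks are assumptions for illustration. None of them is a Claude Cowork or Salesforce API.

```python
class ReviewGate:
    """Hypothetical gate: require review until N drafts in a row need no edits."""

    def __init__(self, required_streak):
        self.required_streak = required_streak
        self.streak = 0

    @property
    def supervised(self):
        return self.streak < self.required_streak

    def submit(self, draft, review, write):
        # Assumed callbacks: review returns the approved record,
        # write stands in for the CRM update.
        if self.supervised:
            approved = review(dict(draft))  # copy, so edits show up as a difference
            # Any correction resets the streak.
            self.streak = self.streak + 1 if approved == draft else 0
            draft = approved
        write(draft)


reviewed, written = [], []


def approve_as_is(record):
    reviewed.append(record)
    return record


gate = ReviewGate(required_streak=2)  # tiny threshold, for the demo only
for step in ["send pricing", "book demo", "loop in legal"]:
    gate.submit({"next_step": step}, approve_as_is, written.append)

print(len(reviewed), len(written))  # 2 3
```

In practice the threshold would be much higher, and occasional spot checks after the gate opens would help catch drift.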

Another sales team hack? For ticket filing, copy a customer Slack thread into Claude Cowork and ask it to summarize the thread, create the ticket, and post it to the finance-tickets channel after approval. Thirty seconds versus three to five minutes. A teammate used Claude Cowork to bulk-correct a field that was wrong across hundreds of Salesforce records, the kind of fix that would otherwise be a painful manual afternoon or a ticket to ops.

Product management

The problem

Product management work spans dozens of activities daily, and most of it happens in meetings. The failure mode is things slipping through the cracks: a decision made in a meeting that nobody wrote down, a customer insight from a sales call that never made it into the PRD. Before Claude Cowork, Claude couldn't help with the core PM work (strategy, roadmaps, PRDs) because it lacked the organizational context to say anything useful.

The approach

The biggest unlock for PMs was plugin stacking. Rather than one PM plugin, the team layers several: the productivity plugin for personal context and calendar, the data plugin for live analytics, the sales plugin for customer insights from calls and tickets, and the product plugin for PRD structure and roadmap methodology.

Individually, each plugin is useful. Stacked, Claude has org context, real usage data, actual customer quotes, and a framework for turning all of it into a PRD, at the same time, in the same session.

The impact

PRDs get written from real data and customer context rather than generic templates. Claude pulls the usage numbers, surfaces the relevant customer feedback, and drafts against the team's PRD structure. The PM's job shifts from gathering to deciding.

Layering plugins compounds their value, because the context from one informs the others: a customer complaint from the sales plugin shapes the priority call in the product plugin, grounded in the usage data from the data plugin.
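
A toy sketch of why combining sources can change the answer. It assumes complaints tagged by feature (standing in for sales context) and weekly user counts (standing in for usage data). The scoring rule, the rank_features helper, and all numbers are hypothetical, not how the plugins actually prioritize.

```python
from collections import Counter


def rank_features(complaints, weekly_users):
    """Hypothetical rule: weight complaint count by how many users are exposed."""
    counts = Counter(complaints)
    scores = {f: n * weekly_users.get(f, 0) for f, n in counts.items()}
    return sorted(scores, key=scores.get, reverse=True)


# Made-up inputs for illustration only.
complaints = ["export", "export", "search"]  # stand-in for sales context
weekly_users = {"export": 1200, "search": 5000}  # stand-in for usage data

loudest = Counter(complaints).most_common(1)[0][0]
ranking = rank_features(complaints, weekly_users)
print(loudest, ranking)  # export ['search', 'export']
```

On complaints alone, export looks most urgent. Weighted by usage, search moves ahead, and the PM still makes the final call.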