8 min read

Introducing Claude Cowork

Until recently, most AI tools have been conversational: you ask a question, and the tool answers in a chat window.

Agents change that relationship. You describe an outcome, and the AI plans the steps, executes them, and delivers something tangible across your files and tools. Coding agents paved the way, and functions beyond software engineering are now transforming their work by building specialized agents.

Claude Cowork, powered by Claude, is the product surface that brings agents to knowledge work, much as Claude Code is the agentic harness for developers. It runs on your desktop and meets your work where it already lives: local files and folders, connected cloud apps like Slack and Google Drive, and the browser via Claude in Chrome. Claude can also work across Excel and PowerPoint, carrying context from one to the other so that an analysis and the deck that presents it come together in a single session.

The difference between Claude Cowork and a chat window is agency. You don't re-explain your brand voice, your data schema, or your approval process on every turn. Claude holds that context across the task and moves between the spreadsheet, the slides, and the memo the way a colleague would.
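
As a rough illustration of that difference, here is a minimal sketch in Python: a chat turn returns text and keeps nothing, while an agent runs a series of steps that share one working context and ends with a file. Every function name, file name, and note in it is hypothetical, and the fixed plan stands in for the planning a model would do. It shows the shape of the loop, not how Claude Cowork is built.

```python
from collections import Counter


def chat(question: str) -> str:
    """One turn: text in, text out, nothing carried forward."""
    return f"Answer to: {question}"


# Hypothetical steps. Each one reads from and writes to the same shared state.
def gather(state: dict) -> None:
    """Collect every line from the .txt files in the working folder."""
    files = state["files"]
    state["lines"] = [
        line
        for name in sorted(files)
        if name.endswith(".txt")
        for line in files[name].splitlines()
    ]


def analyze(state: dict) -> None:
    """Count themes, assuming each line looks like 'theme: comment'."""
    state["themes"] = Counter(line.split(":")[0] for line in state["lines"])


def write_brief(state: dict) -> None:
    """Write the deliverable back into the folder as a new file."""
    rows = [f"- {theme}: {n}" for theme, n in state["themes"].most_common()]
    state["files"]["brief.md"] = "\n".join([f"# {state['outcome']}"] + rows)


def run_agent(outcome: str, files: dict) -> dict:
    """Run a fixed plan (an assumption; a real agent would choose its steps)."""
    state = {"outcome": outcome, "files": dict(files)}
    for step in (gather, analyze, write_brief):
        step(state)
    return state["files"]


# Hypothetical interview notes standing in for a local folder.
folder = {
    "a.txt": "pricing: too high\nonboarding: slow",
    "b.txt": "pricing: confusing tiers",
}
result = run_agent("Themed findings", folder)
print(result["brief.md"])
```

The shared state is the point of the sketch: later steps build on what earlier steps found, so nothing has to be restated between them.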

Chat, Cowork, or Code: choosing the right Claude surface

Claude Cowork is one of three ways to work with Claude in the desktop app. Part of deploying it well is helping people know when to reach for it and when one of the other two is the better fit.

Chat is for quick exchanges: exploring an idea, iterating on a paragraph, or getting an answer without leaving the app you're already in. Most of your organization is already here. In-flow tasks include reading a dense PDF and asking for the one-sentence takeaway, sanity-checking a claim ahead of a meeting, and making sense of a long Slack thread you walked into cold.

Cowork is for knowledge work that takes real effort: pulling information from many sources, making sense of it, and producing something finished, like a document, deck, or spreadsheet. It comes with folder access, enterprise connectors, the browser, scheduled tasks, and plugins. When the output is a deliverable rather than an answer, this is the surface. Cowork excels at projects like turning a folder of customer interview transcripts into a themed findings doc, building a competitive landscape from a dozen vendor sites and their recent announcements, and running a scheduled Friday-morning task (for instance, a weekly revenue report) that pulls metrics from connected tools and drops a formatted brief into a shared folder.

Code is the full development environment for engineers: direct codebase access, plan and code modes, visual diffs, git integration, and local or remote environments. It's where your developers already live, and Claude Cowork doesn't try to replace it. Examples include shipping a feature with tests across a multi-service codebase, building a web application, and migrating legacy code.

Choosing between Chat, Claude Cowork, and Claude Code by task
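
| If the task is...                                                            | Reach for     | Why                                               |
|------------------------------------------------------------------------------|---------------|---------------------------------------------------|
| A question, a rewrite, a quick brainstorm                                    | Chat          | Fast, conversational, no setup                    |
| Research, analysis, or a finished document built from your files and systems | Claude Cowork | Folder access, connectors, skills, scheduled runs |
| Writing, testing, or shipping software                                       | Claude Code   | Codebase access, diffs, git, dev environments     |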

The three share the same Claude underneath; what changes is the workspace around it.

Why Claude Cowork

For business leaders, the value of Claude Cowork shows up in four places.

Speed

With Claude Cowork, work that took hours compresses into minutes. Call prep that took thirty minutes of digging through CRM notes, email threads, and call recordings takes two. A first-pass contract review that blocked a deal for a week happens the same afternoon. That frees employees to spend their time on work that requires judgment, strategy, and cross-functional creativity.

Quality

Claude Cowork produces finished deliverables, not drafts that need another pass: a financial model with formulas that tie, a competitive teardown with cited sources, a QBR narrative written the way your CRO expects to read it, or a customer response that sounds like your brand because it's grounded in your style guide and past replies. Because Cowork pulls directly from your systems of record, such as Google Drive, Excel, PowerPoint, Slack, and Teams, the numbers and names come straight from the source.

Scale

When your best analyst's workflow lives in a skill rather than in her head, it stops being tribal knowledge and becomes organizational infrastructure. Claude Cowork lets organizations tackle complex, multi-step tasks at scale and across teams. The playbook your top AE uses to prep for renewals, the checklist your senior counsel runs on every MSA, and the format your RevOps lead built for pipeline reviews get encoded in shared workflows, so every person on the team works with the same context and processes. Consistency improves because everyone runs the same playbook, and the playbook's value compounds as the team refines it.

Capacity for work you weren't doing

The more interesting effect of Claude Cowork is that it unlocks work that wasn't happening at all because nobody had time to do it: the regulatory monitoring your legal team wanted to run across forty jurisdictions but couldn't staff, the per-account dashboards your sales managers wanted but couldn't get engineering cycles for, or the quarterly competitive sweep marketing always meant to run. This is where functional leads tend to see the biggest return: not from doing the same work faster, but from doing the work that mattered and was never a P0.

Customizing Claude Cowork with plugins

Out of the box, Claude Cowork is a generalist. Plugins are what turn it into a specialist for every function.

A plugin bundles three things:

  • Skills are encoded workflows (markdown files) that tell Claude how your team does something. A variance analysis skill knows which tables to query, what to compare against, and how your CFO likes the output formatted. A morning briefing skill knows to pull today's calendar, check your priority deals, and surface the three things that need attention before 9am. Skills can be invoked directly via slash commands or triggered automatically when Claude recognizes they're relevant.
  • Subagents are autonomous workflows Claude runs end to end without you watching: an agent that monitors regulatory filings across jurisdictions and flags what's material to your business, or one that checks your book of accounts for untracked revenue every Friday.
  • Connectors are two-way integrations built on MCP (Model Context Protocol, a universal standard for connecting AI applications to external data and tools) that let Claude read from and write to the systems your team already uses, including Salesforce, Slack, BigQuery, Docusign, Jira, Google Workspace, and a growing directory of others. Connectors respect your existing permissions; Claude sees what the user sees.
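
Two behaviors in that list, the two ways a skill gets invoked and the rule that Claude sees what the user sees, can be modeled in a few lines of Python. This is a toy sketch under stated assumptions: the skill names, keywords, records, and user names are hypothetical, simple keyword overlap is swapped in for Claude's own judgment of relevance, and the connector is a local access list rather than a real MCP integration.

```python
import re
from dataclasses import dataclass
from typing import Optional


@dataclass(frozen=True)
class Skill:
    name: str
    keywords: frozenset  # assumption: keywords stand in for model judgment


# Hypothetical skills based on the two examples in the text.
SKILLS = [
    Skill("variance-analysis", frozenset({"variance", "budget", "actuals"})),
    Skill("morning-briefing", frozenset({"calendar", "today", "briefing"})),
]


def pick_skill(message: str) -> Optional[Skill]:
    """Return the skill for a message, or None if nothing applies."""
    text = message.strip().lower()
    if text.startswith("/"):
        # Direct invocation: the slash command names the skill exactly.
        command = text.split()[0][1:]
        return next((s for s in SKILLS if s.name == command), None)
    # Automatic trigger: pick the skill with the most matching keywords.
    words = set(re.findall(r"[a-z]+", text))
    best = max(SKILLS, key=lambda s: len(s.keywords & words))
    return best if best.keywords & words else None


class Connector:
    """Hypothetical connector that reuses the source system's access list."""

    def __init__(self, access: dict):
        self.access = access  # record name -> set of users allowed to see it

    def visible_to(self, user: str) -> list:
        """List only the records this user could already open."""
        return sorted(r for r, users in self.access.items() if user in users)


crm = Connector({"deal-101": {"ana", "raj"}, "deal-202": {"raj"}})
print(pick_skill("/morning-briefing").name)          # morning-briefing
print(pick_skill("Compare budget to actuals").name)  # variance-analysis
print(crm.visible_to("ana"))                         # ['deal-101']
```

Filtering by the requesting user inside the connector means the same skill returns different data for different people.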

Plugins are file-based and written in markdown, which means they're portable, version-controllable, and editable by anyone who can write a how-to doc. You don't need an engineering team to build one. Anthropic's own Legal plugin was built by a product lawyer in an afternoon by pointing Claude at the team's existing memos, risk frameworks, and policy documents.
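
To make "file-based" concrete, here is a minimal sketch that writes one skill and one subagent to disk as markdown. The folder layout, file names, header fields, and table names are assumptions for illustration, so check the plugin documentation for the exact structure. The Python is only scaffolding; the same files could be typed by hand in any text editor.

```python
import tempfile
from pathlib import Path

# Assumed layout and header fields; the table names are hypothetical.
PLUGIN_FILES = {
    "skills/variance-analysis/SKILL.md": """\
---
name: variance-analysis
description: Compare actuals to budget and format the result for the CFO.
---
1. Query the budget and actuals tables for the requested month.
2. Compute the variance for each line item.
3. Lead with a short summary, then list the largest variances first.
""",
    "agents/filing-monitor.md": """\
---
name: filing-monitor
description: Monitor regulatory filings and flag what is material.
---
Check new filings in each jurisdiction and report only the material ones.
""",
}


def write_plugin(root: Path) -> list:
    """Write each markdown file under root and return the relative paths."""
    for relative, text in PLUGIN_FILES.items():
        path = root / relative
        path.parent.mkdir(parents=True, exist_ok=True)
        path.write_text(text, encoding="utf-8")
    return sorted(p.relative_to(root).as_posix() for p in root.rglob("*.md"))


# Use a temporary folder so the example leaves nothing behind.
with tempfile.TemporaryDirectory() as tmp:
    written = write_plugin(Path(tmp))
print(written)
```

Because each workflow is plain text in its own file, a change to the team's playbook shows up in version control as an ordinary diff that anyone can review.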