Leveling up with Claude Cowork
Across very different companies, and across teams at Anthropic, the arc was the same: connect Claude to real work, get one deliverable back, encode what worked as a skill, then bundle and share it.
You don't need every employee using the same plugins to call a deployment successful. You need every employee to be more productive than they are today, with a clear path to the next rung of the adoption ladder. You can connect the systems needed to get real work done on day one. Give champions room to build, then provision their work so everyone after them has a leg up.
The teams in this guide didn't transform how they work in a single step. They each took one, then kept going.
Additional resources
Learn
- Introduction to Claude Cowork
- Customize Claude Cowork with plugins
- Getting started with Claude Cowork
- Check out our open-source plugin repository
- Claude Cowork for IT admins (brief)
Watch
- The future of AI at work: Introducing Claude Cowork (webinar)
- Claude Cowork in an hour (webinar)
Get started
- Contact sales for a pilot scoping session
- Explore Claude for Enterprise