A maturity model: Claude Cowork in five levels

The most common question we hear from new teams exploring Claude Cowork is some version of "where do I even start?" The most useful answer we've found is to think of adoption as a ladder: each rung builds on the one below it, and nobody is expected to jump straight to the top. Here is the step-by-step ladder we suggest:

The five levels of Claude Cowork adoption
LevelsWhat it looks likeExample
Level 0Use Cowork as a chat Q&A. Connect Slack or Drive, ask a question, get an answer."Summarize what was decided in #project-atlas this week."
Level 1Building something. Claude reads your files and connects to your tools to create something new: a deck, an email, a spreadsheet, a diagram. Your data and systems are your oyster."Here's the deal folder. Draft an investment memo."
Level 2Turn it into a skill. One markdown file runs the same task the same way every time.A /variance-analysis skill that knows your tables, your thresholds, and your CFO's preferred format.
Level 3Bundle skills, build your own, and schedule them to run on their own. Have the skill return analysis or run a daily workflow.A morning briefing that fires at 7:30am, pulling calendar, pipeline, and overnight Slack into one page.
Level 4Create a plugin for every department. Sales, Legal, Finance, Marketing each run a curated, admin-provisioned bundle.Anthropic's Legal plugin: intake triage, regulatory monitoring, and exec updates, encoded once and shared with the whole team.
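
To make Level 2 concrete, here is a rough sketch of what the markdown file behind a /variance-analysis skill might contain. It shows how tables, thresholds, and a preferred format can be written down once and reused. The layout (a short name-and-description header followed by plain-language instructions) is an assumption, so check the current skill documentation for the exact format. The table names, thresholds, and report structure are hypothetical placeholders for your own.

```markdown
---
# Assumed header fields; confirm against the current skill documentation.
name: variance-analysis
description: Compare monthly actuals to budget and flag material variances in the CFO's preferred format.
---

# Variance analysis

## Inputs
<!-- Hypothetical table names: replace with your own. -->
- Actuals: `monthly_actuals`
- Budget: `monthly_budget`

## Steps
<!-- Hypothetical thresholds: replace with your own. -->
1. Match actuals to budget by cost center and month.
2. For each line, compute variance = actual - budget.
3. Compute variance % = variance / budget * 100. If budget is zero, report "n/a".
4. Flag a line when the absolute variance exceeds $50,000 or the absolute variance % exceeds 5%.
5. If an input is missing or incomplete, say so and stop. Do not estimate.

## Output format
<!-- Hypothetical stand-in for your CFO's preferred format. -->
- A three-sentence summary at the top.
- One table of flagged lines, sorted by absolute variance, largest first.
- One line per flagged item on the likely driver, citing the source row.
```

Because the thresholds and format live in the file and not in each person's prompt, everyone who runs the skill starts from the same rules.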

Chat is everyone's Level 0. Claude Cowork is where Levels 1 through 4 happen for knowledge work, and Claude Code is where the same progression happens for engineering. Almost everyone is at Level 0 today, and that's a perfectly fine place to be on day one. The job of a deployment is to move every user one level higher than they are now and to make sure the path upward is paved; nobody needs to reach Level 4 in the first month.

The rest of this guide follows that path: Section 3 covers getting teams from Level 0 to Level 1, Section 4 covers moving the organization from Level 1 to Level 4, and Section 5 shows what Level 4 looks like in practice across four Anthropic teams.

Thomson Reuters: Moving judgment up the stack

Thomson Reuters piloted Claude Cowork with Claude Enterprise across teams that don't typically build software. The pattern they saw: non-developers moved further into automation and light prototyping, using the documents and data they already work with every day. The skeptics converted not after a demo, but after a couple of hours running real workflows.

“Claude Cowork helps teams do work at a scale that was hard to justify before. The human role becomes validation, refinement, and decision-making. Not repetitive rework.”
Joel Hron, CTO, Thomson Reuters